Claude Academy
Quiz 1 of 1 · AI Capabilities and Limitations
Course Quiz
Quiz · 8 min

Getting started
  Intro to AI Capabilities and Limitations
  What We Mean by AI
  How AI Gets Its Character

Next Token Prediction
  Next Token Prediction
  Try It Out: Next Token Prediction

Knowledge
  Knowledge
  Try It Out: Knowledge

Working Memory
  Working Memory
  Try It Out: Working Memory

Steerability
  Steerability
  Try It Out: Steerability

Putting it all together and next steps
  When Properties Collide
  Next Steps

Course Quiz
Completion badge