Welcome to the AI Capabilities and Limitations Course
Intro to AI Capabilities and Limitations · 4 min
The 4D Framework teaches YOU how to collaborate with AI. This course teaches you what AI can and can't do when it works with you. Together they're one system: human competencies on one side and machine properties on the other.
A mental model of the machine
Key takeaways
- The AI Fluency Framework (4Ds) describes human competencies. This course describes the machine properties those competencies respond to.
- Generative AI has four core properties: next token prediction, knowledge, working memory, and steerability.
- This material is durable because the properties stay stable even as models improve. The boundaries of each property shift, but the properties themselves remain the same.
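If it helps to see the four properties in miniature, here is a toy sketch. It swaps in a simple word-pair (bigram) counter for a real model, so treat the mapping to each property as a loose analogy, not a description of how Claude or any other assistant is built. The corpus and the names `CORPUS`, `train`, and `generate` are all made up for illustration.

```python
from collections import Counter, defaultdict

# Assumption: this made-up sentence stands in for training data.
CORPUS = "the cat sat on the mat and the cat sat on the rug".split()


def train(tokens):
    """Hypothetical helper: count which word follows which ("knowledge")."""
    counts = defaultdict(Counter)
    for current, following in zip(tokens, tokens[1:]):
        counts[current][following] += 1
    return counts


def generate(counts, prompt, max_new_tokens):
    """Hypothetical helper: extend the prompt one word at a time."""
    tokens = prompt.split()  # "Steerability": the prompt sets the starting point.
    for _ in range(max_new_tokens):
        # "Working memory": this toy only looks at the most recent word.
        followers = counts.get(tokens[-1])
        if not followers:
            break  # No recorded follower for this word, so stop.
        # "Next token prediction": append the most frequent follower.
        tokens.append(followers.most_common(1)[0][0])
    return " ".join(tokens)


model = train(CORPUS)
print(generate(model, "the", 4))      # the cat sat on the
print(generate(model, "mat", 3))      # mat and the cat
print(generate(model, "the dog", 4))  # the dog
```

Changing the prompt changes the output, and a word missing from the corpus ("dog") leaves the toy with nothing to add. A bigger corpus or a longer memory would move those boundaries without changing the basic loop.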
Exercises
Mapping Your Current AI Use
Why? This is the foundation for every exercise that follows in this course.
- List 4–6 tasks you've actually used AI for in the last two weeks. If you haven't used AI much yet, list tasks you'd like to use it for. Be specific: "drafted a client email explaining a project delay" tells you something. "Writing" doesn't.
- For each task, answer in one line: did the output land on the first try, or did you need to rework it before it was usable? Don't overthink this. A quick gut check is fine.
- Now share your list with Claude (or any AI assistant) and ask: "For each of these tasks, what's one way this could go wrong if I'm not paying attention?" See if the failure modes it names feel relatable. If they don't, push back: "That doesn't match my experience. Here's what actually went wrong..."
Hold onto this list. You'll return to it in every lesson, and it'll look different each time you do.
Lesson reflection
- Which of your listed tasks felt "safe" to hand to AI, and which felt risky? Can you articulate why yet?
- What's one AI behavior you've noticed (good or bad) that you couldn't explain at the time?
What's next
Before we get to the four properties, we need to draw a line around what "AI" means in this course. We're talking specifically about generative AI, so next we'll look at how it differs from other forms of AI.