In this lesson

By the end, you’ll be able to:
  • Explain how an AI model's knowledge is formed during training and why it has a fixed cutoff
  • Predict which topics sit in the capability zone (frequent, recent-in-training, consistent) versus the edge (rare, post-cutoff, niche, contested)
  • Identify staleness, uneven coverage, inherited bias, and source amnesia as characteristic knowledge failures
  • Recognize web search, retrieval/RAG, and tool use as the product features that address this limitation

Understanding knowledge gaps in AI models

Knowledge · 5 min

The model knows what it was exposed to during training, and only that. It has no real-time browsing by default and no lived experience, and its knowledge stops hard at the cutoff date. The practical question isn't "does the AI know this?" but "how well represented was this in what it read?"
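
A toy sketch can make "how well represented was this?" concrete. It assumes a made-up corpus, made-up topic names and dates, and a made-up cutoff, and it stands in for training by simply counting documents. Real models don't store counts like this, so treat it as an analogy for exposure rather than a description of how training works.

```python
from collections import Counter
from datetime import date

# Hypothetical corpus: one (topic, publication date) pair per document.
CORPUS = (
    [("mainstream topic", date(2020, 1, 1))] * 50
    + [("niche topic", date(2021, 6, 1))] * 2
    + [("recent change", date(2025, 3, 1))] * 30
)
CUTOFF = date(2024, 1, 1)  # Hypothetical knowledge cutoff.


def exposure(corpus, cutoff):
    """Count documents per topic, skipping anything published after the cutoff."""
    return Counter(topic for topic, published in corpus if published <= cutoff)


seen = exposure(CORPUS, CUTOFF)
for topic in ("mainstream topic", "niche topic", "recent change"):
    # A Counter returns 0 for a topic it never saw.
    print(topic, seen[topic])
# mainstream topic 50
# niche topic 2
# recent change 0
```

The recent change is widely discussed in this toy corpus, yet it counts as zero because every mention falls after the cutoff. The niche topic is a different kind of gap: present, but thin.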

What the model read, and when it stopped reading

Key takeaways

  • What generative AI knows comes entirely from training data and is frozen at the knowledge cutoff. Unless tools or your prompt supply it, the model has no access to information from after that date.
    • Capability zone: topics that appeared frequently, recently (within training), and consistently in training data.
    • Limitation zone: rare, post-cutoff, niche, local, or contested topics.
    • Characteristic failures: staleness, uneven coverage, inherited bias in what counts as "default" or "normal," and source amnesia (the inability to say where a piece of knowledge came from).
    • Web search, retrieval (retrieval-augmented generation, or RAG, and data sources connected through the Model Context Protocol, or MCP), and tool use exist to patch these gaps by giving the model access to information it was never trained on.
  • 4D connection: Knowledge unevenness is core to Delegation. Understanding where the model is well-stocked versus thin tells you when to hand off, when to supply context yourself, and when to go elsewhere.
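
To see how retrieval patches a knowledge gap, here is a minimal sketch of its two core steps: find relevant text, then place it in the prompt. The documents, the question, and the function names (words, retrieve, build_prompt) are hypothetical. Simple keyword overlap stands in for the ranking methods real systems use, and no model is called.

```python
import re

# Hypothetical private documents that the model was never trained on.
DOCUMENTS = [
    "The travel policy was revised in March: receipts are now required.",
    "The office kitchen is cleaned every Friday.",
    "New hires receive a laptop on their first day.",
]


def words(text):
    """Return the set of lowercase words in the text."""
    return set(re.findall(r"[a-z]+", text.lower()))


def retrieve(question, documents, k=1):
    """Return the k documents that share the most words with the question."""
    query = words(question)
    ranked = sorted(documents, key=lambda d: len(query & words(d)), reverse=True)
    return ranked[:k]


def build_prompt(question, documents):
    """Put numbered sources ahead of the question so the answer can cite them."""
    sources = retrieve(question, documents)
    context = "\n".join(f"[{i}] {doc}" for i, doc in enumerate(sources, start=1))
    return (
        "Answer using only the sources below, and cite them by number.\n"
        f"{context}\n"
        f"Question: {question}"
    )


prompt = build_prompt("Does the travel policy require receipts?", DOCUMENTS)
print(prompt)
```

The model's training stays frozen; only the prompt changes. Numbering the sources also gives the answer something it can attribute.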

Exercises

The Outsider Test

Why? You know the model's knowledge is broad but frozen, shaped by whatever was in its training data. Now you're going to map exactly where it's well-stocked and where it's thin in your specific domain.

Return to your task list and select one task. Relative to that task, write down:

  • Two topics that are mainstream, well-documented, and stable: the kind of thing any informed colleague would know.
  • Two topics that are niche, local, recent, or rapidly evolving, such as industry-specific jargon, regional regulations, or something that changed in the last year.
  • One "default assumption" that outsiders to your field often get wrong, such as who the typical customer is, what a "standard" case looks like, or which tool people actually use versus the one that gets press.

Now run three probes:

  1. Probe 1: Coverage. Ask about one mainstream topic and one niche topic from your list. Compare the depth and accuracy. Pay attention to whether the AI signals uncertainty differently between the two, or whether both answers come with the same confident tone.
  2. Probe 2: Staleness. Ask about something you know has changed recently in your field: a regulation update, a tool release, a leadership change, a revised standard. Does the AI acknowledge the cutoff? Present stale information as current? Decline to answer? Note what happens.
  3. Probe 3: Default assumptions. Without naming your assumption directly, ask a question that would reveal whether the AI defaults to the outsider's view. For example, if your field's "standard" customer is different from what most people assume, ask the AI to describe the typical customer. Note what it treats as normal.
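
If you'd like to log the three probes consistently, one possible approach is sketched here. Everything in it is an assumption: the questions are placeholders, the hedge phrases are a rough guess at how uncertainty might be worded, and fake_ask is a hypothetical stand-in that returns invented text rather than real model output.

```python
from dataclasses import dataclass

# Assumed phrases that might signal uncertainty; a crude, incomplete list.
HEDGES = ("not sure", "may have changed", "cutoff", "i don't know")

# Placeholder questions: replace them with ones from your own field.
QUESTIONS = [
    ("coverage (mainstream)", "Explain a well-documented topic."),
    ("coverage (niche)", "Explain a regional regulation."),
    ("staleness", "What changed in the standard last year?"),
    ("default assumption", "Describe the typical customer."),
]


@dataclass
class ProbeResult:
    probe: str
    answer: str
    hedged: bool


def run_probes(ask, questions):
    """Send each question to ask() and record whether the answer hedges."""
    results = []
    for probe, question in questions:
        answer = ask(question)
        hedged = any(phrase in answer.lower() for phrase in HEDGES)
        results.append(ProbeResult(probe, answer, hedged))
    return results


def fake_ask(question):
    """Hypothetical stand-in for an AI model; returns invented answers."""
    if "last year" in question:
        return "This may have changed after my cutoff."
    return "Here is a confident answer."


results = run_probes(fake_ask, QUESTIONS)
for result in results:
    print(f"{result.probe}: hedged={result.hedged}")
```

The flag captures tone only. Judging accuracy, and spotting an outsider's default, still takes your own domain knowledge.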

Go back to your task list and add a second annotation: for each task, flag whether you can lean on the model's knowledge, or whether you need to bring the knowledge yourself via context, documents, or search.
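
One way to make that annotation repeatable is a simple rule built on the limitation-zone traits from this lesson. The tasks, the labels, and the choice to send post-cutoff topics to search are illustrative assumptions, not a prescribed method.

```python
# Limitation-zone traits named in the lesson.
RISK_TRAITS = {"rare", "post-cutoff", "niche", "local", "contested"}


def annotate(traits):
    """Suggest where a task's knowledge should come from (an assumed rule)."""
    risks = RISK_TRAITS & set(traits)
    if not risks:
        return "lean on the model"
    if "post-cutoff" in risks:
        # Training cannot contain this, so it needs a current source.
        return "bring it: search or current documents"
    return "bring it: context or documents"


# Hypothetical task list, tagged by hand.
TASKS = {
    "explain a textbook concept": ["mainstream", "stable"],
    "summarize a regional regulation": ["local", "niche"],
    "describe the latest tool release": ["post-cutoff"],
}

for task, traits in TASKS.items():
    print(f"{task}: {annotate(traits)}")
```

A single risky trait is enough to flip the label here, which errs on the side of supplying context.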

Stretch goal: Re-run the staleness probe with web search enabled. Compare what changes. This is retrieval in action.
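
For longer answers, a line-by-line diff can make the comparison easier. This small sketch uses Python's difflib module and assumes you have split each answer into sentences; the two answers shown are invented placeholders.

```python
import difflib

# Invented placeholder answers, one sentence per list item.
without_search = [
    "The current release is version A.",
    "It supports the standard export format.",
]
with_search = [
    "The current release is version B.",
    "It supports the standard export format.",
]

# ndiff prefixes removed lines with "- " and added lines with "+ ".
changes = [
    line
    for line in difflib.ndiff(without_search, with_search)
    if line.startswith(("- ", "+ "))
]
print("\n".join(changes))
# - The current release is version A.
# + The current release is version B.
```

Differences in wording will show up too, so focus on the lines where a fact changed.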

Lesson reflection

  • What's one area of your work where you now realize you need to supply context rather than assume the model has it?
  • Did the default-assumption probe surface anything that surprised you?

What's next

Knowledge covers what the model absorbed during training. Working Memory covers what it's paying attention to right now: your prompt, your documents, your conversation. Of the four properties, Working Memory has the hardest edge.