In this lesson

By the end, you’ll be able to:
  • Synthesize the four properties and training fingerprints into a working mental model
  • Connect the Capabilities and Limitations framework to the 4D Framework as two halves of one system
  • Identify one concrete change to make in your AI practice this week

Applying the 4D Framework to get better AI outputs

Next Steps · 5 min

Summary

Fluent AI use isn't about memorizing every failure mode. It's about holding a small, clear model of the machine in your head, so that when something goes wrong you can recognize which kind of wrong it is and respond accordingly.

A small model of the machine

Key takeaways

  • You now hold a working mental model: the four properties are continuums, and characteristic failures arise where those properties intersect.
  • The Capabilities and Limitations framework and the 4D Framework are two sides of one system. The properties explain what the 4D competencies are responding to.
  • Calibrated trust means locating your task on each continuum and matching your verification and context habits to where it sits.
  • Models will keep changing. The shape of these properties stays useful even as the exact boundaries shift.

Exercises

Your Commitment

Return one last time to your task list from Lesson 1. For each task, jot down a quick gut read: where does it land on each property's continuum, and what mitigations might you need?

Now pick one task and one change you'll make to it this week (a verification step, a standing-context setup, a checkpoint, or a habit of stating the goal and not just the format). Write it down.

Lesson reflection

  • What's the single biggest shift in how you think about AI behavior from Lesson 1 to now?
  • Which of the 4Ds feels most immediately sharpened by what you've learned here?

What's next

If you haven't yet taken the AI Fluency Framework & Foundations course, that's the natural next step. This course gave you the machine-side context; that one goes deep on the human competencies that respond to it. And keep testing edges: the properties stay stable, but where the lines sit will keep moving as models improve.