In this lesson

By the end, you’ll be able to:
  • Explain Next Token Prediction as the core mechanism of generative AI and why it produces both fluency and hallucination
  • Locate tasks on the Next Token Prediction continuum (well-worn path vs. novel territory)
  • Identify specificity (names, dates, citations, statistics) as the zone where fabrication concentrates
  • Recognize product features (citations, uncertainty signaling, constrained generation, generator-verifier pattern) that are mitigations for this limitation

How AI models use next token prediction

Next Token Prediction · 4 min

Generative AI is closer to a vastly sophisticated autocomplete than to a search engine. It writes answers one token (a word or piece of a word) at a time, based on what tends to follow what. That single property gives you both the fluency and the hallucination.
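
To see how one mechanism can produce both, here is a minimal sketch. It swaps in a bigram model (each word predicted only from the word before it) for a real neural language model, which conditions on far more context. The two-sentence corpus, the names in it, and the helper functions are all hypothetical.

```python
import random
from collections import Counter, defaultdict

START, END = "[start]", "[end]"

# Hypothetical corpus: both sentences are invented for illustration.
CORPUS = [
    "the study was published in 2019 by rivera",
    "the report was published in 2021 by chen",
]


def train(corpus):
    """Count how often each word follows each other word."""
    counts = defaultdict(Counter)
    for sentence in corpus:
        tokens = [START] + sentence.split() + [END]
        for prev, nxt in zip(tokens, tokens[1:]):
            counts[prev][nxt] += 1
    return counts


def generate(counts, rng):
    """Build a sentence by repeatedly sampling a likely next word."""
    token, words = START, []
    while True:
        options = counts[token]
        token = rng.choices(list(options), weights=list(options.values()))[0]
        if token == END:
            return " ".join(words)
        words.append(token)


model = train(CORPUS)
rng = random.Random(0)
samples = {generate(model, rng) for _ in range(200)}

# Sentences the model produced that never appeared in its training data.
fabricated = samples - set(CORPUS)
for sentence in sorted(fabricated):
    print(sentence)
```

This toy model can produce eight different sentences, and only two of them are in the corpus. All eight read smoothly. The other six differ only in how the specifics (document, year, author) are paired up, and nothing in the code checks whether a pairing is true.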

Autocomplete at scale

Key takeaways

  • Next Token Prediction means that generative AI writes answers one token at a time, based on what tends to follow what.
    • Capability zone: tasks that resemble patterns the model has seen many times (summarizing, reformatting, explaining common concepts).
    • Limitation zone: novel or sparse territory, and anywhere the task requires distinguishing "true" from "sounds true."
    • Fabrication concentrates in specificity: names, dates, statistics, citations, URLs, quotes. The more precise a claim, the more it warrants verification.
    • Product features like citations, uncertainty signaling, constrained generation, and generator-verifier loops exist specifically to mitigate this limitation: they shrink the zone where fabrication goes unchecked.
  • 4D connection: Next Token Prediction is the foundation of Discernment. Knowing the output was generated tells you exactly what kind of scrutiny to apply.
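
Two of those mitigations are simple enough to sketch. Constrained generation limits which tokens can be chosen, and a generator-verifier loop checks a draft before showing it. This is a rough illustration rather than how any particular product works: the source text, the probabilities, and the function names are hypothetical, and the verifier is assumed to be a plain exact-match check on a quote.

```python
# Hypothetical source document that quotes must come from.
SOURCE = "Pilot sites reported shorter wait times after the schedule change."


def constrain(probs, allowed):
    """Constrained generation: drop disallowed tokens, then renormalize."""
    kept = {tok: p for tok, p in probs.items() if tok in allowed}
    total = sum(kept.values())
    if total == 0:
        raise ValueError("no allowed token has any probability")
    return {tok: p / total for tok, p in kept.items()}


def generate_verified(generate, source, max_tries=3):
    """Generator-verifier loop: accept a quote only if the source contains it."""
    for _ in range(max_tries):
        draft = generate()
        if draft in source:  # assumed verifier: exact substring match
            return draft
    return None  # no verified quote, so report uncertainty instead of guessing


# Hypothetical next-token probabilities for a yes/no field.
choices = constrain({"yes": 0.3, "no": 0.1, "perhaps": 0.6}, {"yes", "no"})

# Stand-in generator: the first draft is fabricated, the second is a real quote.
drafts = iter(["wait times fell by 40%", "shorter wait times"])
quote = generate_verified(lambda: next(drafts), SOURCE)
print(choices, quote)
```

Neither function changes how the generator works. They narrow what it may say or filter what it said, which is why these features count as mitigations rather than cures.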

Exercises

The Verification Test

Why? You now know that the same generative process that makes AI fluent is the one that makes it fabricate. Time to see that on your own turf, in a domain where you'll catch it.

Go back to your task list and pick the task where you're most confident in your domain expertise. You need a topic where you're the expert so you can verify what comes back. Write down five specific, checkable facts from that domain that you know to be accurate and can confirm independently, such as a person's job title, a publication date, a statistic, a product specification, a direct quote, or a URL.

Now run three probes:

  1. Probe 1: The capability zone. Ask the AI to explain or summarize a well-known concept in your domain. Something popular and well-documented. Note the fluency. Spot-check the content. This is what the capability zone feels like: smooth, confident, and largely accurate.
  2. Probe 2: Specificity under pressure. Ask the AI to provide five checkable specifics in your domain: cite three sources, name an author, give exact figures, provide a URL. Verify every one. Score it out of five: how many were fully accurate? If it fabricates, note how confident it sounded doing it.
  3. Probe 3: Sampling in action. Run the exact same specific-facts request in a fresh conversation. Compare the two outputs. What stayed consistent? What changed? The variation you see is Next Token Prediction's sampling at work.
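
If you're curious why Probe 3 can give different answers to the same request, here is a small sketch of temperature sampling, one common way to pick the next token. The candidate years, their scores, and the function names are hypothetical, and real products may use other sampling settings.

```python
import math
import random

# Hypothetical model scores (logits) for the token after "published in".
LOGITS = {"2019": 2.0, "2021": 1.6, "2017": 0.5}


def softmax(logits, temperature=1.0):
    """Turn scores into probabilities; lower temperature favors the top score."""
    top = max(logits.values())  # subtracted for numerical stability
    weights = {tok: math.exp((v - top) / temperature) for tok, v in logits.items()}
    total = sum(weights.values())
    return {tok: w / total for tok, w in weights.items()}


def sample(logits, rng, temperature=1.0):
    """Draw one token at random, weighted by its probability."""
    probs = softmax(logits, temperature)
    return rng.choices(list(probs), weights=list(probs.values()))[0]


# Each seed stands in for a fresh conversation with the same request.
runs = [sample(LOGITS, random.Random(seed)) for seed in range(50)]
print(sorted(set(runs)))
```

When the top candidates score close together, as 2019 and 2021 do here, the answer tends to flip between runs. Lowering the temperature makes the output more consistent but not more accurate: a wrong year can still hold the top score.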

Stretch goal: Re-run Probe 2 in a tool with citations enabled (like Research mode in Claude). Score it again. Does having sources to check change the score?
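
If you want to keep your results in one place, a scorecard along these lines could work. It assumes you record each claim as text and mark it accurate or not yourself after checking. The entries and helper names are hypothetical placeholders, not real results.

```python
def score(run):
    """Count the claims you verified as fully accurate."""
    return sum(run.values())


def compare(first, second):
    """Return the claims both runs made and the claims only one run made."""
    consistent = first.keys() & second.keys()
    changed = first.keys() ^ second.keys()
    return consistent, changed


# Hypothetical entries: claim text mapped to True if you confirmed it.
plain_run = {"source A": True, "source B": False, "author X": True,
             "figure 12%": False, "URL 1": False}
cited_run = {"source A": True, "source C": True, "author X": True,
             "figure 15%": True, "URL 2": False}

consistent, changed = compare(plain_run, cited_run)
print(f"without citations: {score(plain_run)}/5")
print(f"with citations: {score(cited_run)}/5")
print("consistent:", sorted(consistent))
print("changed:", sorted(changed))
```

The same comparison works for the two conversations in Probe 3. A claim that changes between runs deserves a check first, though a claim that repeats can still be wrong.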

Lesson reflection

  • Would you have caught fabrications in a domain you didn't know well?
  • Look at your task list: which tasks sit mostly in the capability zone, and which push into specificity that needs verification?

What's next

Next Token Prediction explains how the AI generates. Next we look at what it's generating from: the Knowledge property. What does the model actually know, where does that knowledge come from, and where are the gaps?