Claude Academy
Lesson 5 of 13 · AI Capabilities and Limitations
Try It Out: Next Token Prediction
Lesson 5 · 5 min

Getting started
  Intro to AI Capabilities and Limitations
  What We Mean by AI
  How AI Gets Its Character
Next Token Prediction
  Next Token Prediction
  Try It Out: Next Token Prediction
Knowledge
  Knowledge
  Try It Out: Knowledge
Working Memory
  Working Memory
  Try It Out: Working Memory
Steerability
  Steerability
  Try It Out: Steerability
Putting it all together and next steps
  When Properties Collide
  Next Steps
Course Quiz
Quiz
Completion badge