Claude Academy
Lesson 7 of 13 · AI Capabilities and Limitations
Try It Out: Knowledge
Duration: 5 min
Getting started
  Intro to AI Capabilities and Limitations
  What We Mean by AI
  How AI Gets Its Character
Next Token Prediction
  Next Token Prediction
  Try It Out: Next Token Prediction
Knowledge
  Knowledge
  Try It Out: Knowledge
Working Memory
  Working Memory
  Try It Out: Working Memory
Steerability
  Steerability
  Try It Out: Steerability
Putting it all together and next steps
  When Properties Collide
  Next Steps
Course Quiz
Quiz
Completion badge