Context Degradation

When more context makes things worse

A natural instinct when using AI is to give it everything. Paste in the whole document. Include every message. Add all the context you can find. More information means better answers, right?

Not always. Anyone who has crammed for an exam knows intuitively that there's a limit to how much you can hold in mind at once, and that the things in the middle tend to disappear first.

Before we talk about how this affects AI models, let's see how it affects you.

The Memory Test

[Interactive exercise: a word-list memory test]

The U-Shaped Curve

What you just experienced has a name: the serial position effect. Psychologists have studied it for over a century. Items at the beginning of a list benefit from primacy (they get rehearsed more), and items at the end benefit from recency (they're still fresh). The middle gets neither advantage.
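
If you want to see the curve in your own results, you can score several rounds of a memory test by list position. This is a minimal sketch, assuming every list has the same length; the function name, the word lists, and the recalled answers are all made up for illustration and are not real study data.

```python
def recall_by_position(studied, recalled):
    """Return the fraction of trials in which each list position was recalled."""
    # Assumption: every studied list has the same length.
    hits = [0] * len(studied[0])
    for words, answer in zip(studied, recalled):
        # Recall order doesn't matter here, only whether the word came back.
        remembered = {word.lower() for word in answer}
        for position, word in enumerate(words):
            if word.lower() in remembered:
                hits[position] += 1
    return [count / len(studied) for count in hits]


# Hypothetical trials, invented only to show the bookkeeping.
studied = [
    ["river", "candle", "tiger", "spoon", "cloud"],
    ["piano", "bridge", "lemon", "saddle", "forest"],
]
recalled = [["river", "cloud", "candle"], ["forest", "piano"]]

rates = recall_by_position(studied, recalled)
print(rates)  # [1.0, 0.5, 0.0, 0.0, 1.0]
```

Plot those rates against position over enough real trials and you would expect the U shape: high at both ends, low in the middle.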

The fascinating part: large language models exhibit the same pattern. In 2023, researchers at Stanford tested what happens when you place a key fact at different positions within a long context window. Accuracy was highest when the fact appeared at the very beginning or very end — and dropped by more than 30% when it was buried in the middle.
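
The basic shape of that kind of experiment is easy to sketch: keep the content fixed, slide the key fact through every slot, and score the answer each time. This is not the researchers' code. The ask function is a hypothetical placeholder for a call to whatever model you use, and the stand-in below deliberately reads only the first and last passages so the script runs on its own. The test case is invented.

```python
def position_sweep(ask, cases):
    """Return accuracy for each slot the key fact can occupy."""
    # Assumption: every case has the same number of distractor passages.
    slots = len(cases[0]["distractors"]) + 1
    scores = []
    for slot in range(slots):
        correct = 0
        for case in cases:
            passages = list(case["distractors"])
            passages.insert(slot, case["fact"])  # only the position changes
            prompt = "\n\n".join(passages) + "\n\nQuestion: " + case["question"]
            # Crude scoring: does the expected answer appear in the reply?
            if case["answer"].lower() in ask(prompt).lower():
                correct += 1
        scores.append(correct / len(cases))
    return scores


def edges_only(prompt):
    """Hypothetical stand-in for a model: echoes only the outer passages."""
    passages = prompt.split("\n\n")[:-1]  # drop the question
    return passages[0] + " " + passages[-1]


cases = [{
    "fact": "The locker code is 4417.",
    "question": "What is the locker code?",
    "answer": "4417",
    "distractors": ["Filler one.", "Filler two.", "Filler three.", "Filler four."],
}]

scores = position_sweep(edges_only, cases)
print(scores)  # [1.0, 0.0, 0.0, 0.0, 1.0]
```

The stand-in produces an exaggerated U by construction. Swap in a real model and many more cases to measure how strong the effect is for your own setup.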

This isn't a quirk. It's structural. Transformer attention patterns naturally weight the edges of the context window more heavily.
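
A toy calculation hints at how structure alone can favor the edges. It assumes an idealized stack of layers in which each token attends evenly to itself and all earlier tokens, and keeps half of its own signal through a residual connection. Those assumptions, including the 50/50 split, are illustrative; real models learn uneven attention, so treat this as one possible contributing factor rather than a full explanation.

```python
def influence_on_last_token(length, layers):
    """Share of the final token's signal traced back to each input position."""
    # Assumption: half residual, half uniform attention over positions 0..i.
    layer = [
        [(0.5 if j == i else 0.0) + (0.5 / (i + 1) if j <= i else 0.0)
         for j in range(length)]
        for i in range(length)
    ]
    # Start at the last token and trace backward through each layer.
    share = [0.0] * (length - 1) + [1.0]
    for _ in range(layers):
        share = [
            sum(share[i] * layer[i][j] for i in range(length))
            for j in range(length)
        ]
    return share


share = influence_on_last_token(length=9, layers=2)
print(round(share[0], 3), round(share[4], 3), round(share[-1], 3))
# 0.134 0.076 0.309
```

In this toy, the first position gains because every later token can see it, and the last position gains because its own signal carries straight through. The middle gets neither boost.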

What This Means for Prompting

If you paste a 20-page document into a prompt and ask a question about something on page 11, the model is more likely to miss it than something on page 1 or page 20. This has real implications for how you structure context.
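
One way to act on this is to copy the page that matters out of the middle and repeat it right next to the question. The sketch below assumes simple word overlap is good enough to guess the relevant page; the helper names, the prompt labels, and the sample document are all hypothetical.

```python
import re


def words(text):
    """Lowercase word set used for a rough relevance match."""
    return set(re.findall(r"[a-z0-9]+", text.lower()))


def prompt_with_excerpt(pages, question):
    """Keep the full document, then repeat the best-matching page at the end."""
    # Assumption: the page sharing the most words with the question is relevant.
    query = words(question)
    best = max(range(len(pages)), key=lambda i: len(query & words(pages[i])))
    document = "\n\n".join(
        f"[Page {number}] {page}" for number, page in enumerate(pages, start=1)
    )
    return (
        f"{document}\n\n"
        f"Most relevant excerpt (page {best + 1}): {pages[best]}\n\n"
        f"Question: {question}"
    )


# Hypothetical 20-page document with the answer on page 11.
pages = ["General background text."] * 20
pages[10] = "The warranty lasts 18 months."

prompt = prompt_with_excerpt(pages, "How long does the warranty last?")
print(prompt.split("\n\n")[-2])
# Most relevant excerpt (page 11): The warranty lasts 18 months.
```

Page 11 is still in its original spot, but a copy now sits near the end of the prompt, where it is less likely to be overlooked.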

The practical advice is straightforward: put your most important instructions at the beginning and end of the context. If a constraint absolutely must be followed, state it early in the system prompt and restate it near the end. Don't rely on the model to give equal weight to everything in between.
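
In code, that advice amounts to sandwiching the long material between two copies of the rules. Here is a minimal sketch; the function name, the wording of the labels, and the plain dictionary it returns are assumptions, not any particular provider's API format.

```python
def build_prompt(rules, context, task):
    """State critical rules up front and restate them after the long context."""
    rule_block = "\n".join(f"- {rule}" for rule in rules)
    # First copy: early, in the system prompt.
    system = f"Always follow these rules:\n{rule_block}"
    # Second copy: the very last thing the model reads.
    user = f"{context}\n\n{task}\n\nReminder, these rules still apply:\n{rule_block}"
    # Hypothetical shape; adapt it to the request format you actually use.
    return {"system": system, "user": user}


prompt = build_prompt(
    rules=["Answer in under 100 words.", "Quote the source for every claim."],
    context="(a long pasted document goes here)",
    task="Summarize the refund policy.",
)
print(prompt["system"])
print(prompt["user"])
```

Keeping the rules in one list means the two copies can't drift apart. Reserve this treatment for the few constraints that truly matter, since repeating everything just makes the prompt longer.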

This is the starting point, not the ceiling. As you get more fluent, you'll find more sophisticated ways to structure context so the model reliably picks up what matters: choosing where in the window information sits, deciding what to include and what to cut, and keeping critical instructions from sliding into the dead zone in the middle. The goal is always the same: make it obvious to Claude what you actually need.

The Bigger Picture

Context degradation is why "just give it more context" is not always the answer. Every piece of context you add pushes other pieces toward the middle, the attention dead zone. This is the core tension of context engineering: not just what to include, but where to put it and what to leave out.
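
All three decisions can be sketched in a few lines: rank the pieces, cut what doesn't fit a budget, and place the strongest pieces at the edges. This assumes you already have a relevance score for each piece and uses a word count as a rough stand-in for tokens; the function name, scores, and sample pieces are hypothetical.

```python
def pack_context(chunks, word_budget):
    """Pick chunks within a budget and order them so the best sit at the edges."""
    # What to include: consider the highest-scoring chunks first.
    ranked = sorted(chunks, key=lambda chunk: chunk[1], reverse=True)

    # What to leave out: skip any chunk that would exceed the budget.
    # Assumption: word count approximates the real token count.
    kept, used = [], 0
    for text, _score in ranked:
        size = len(text.split())
        if used + size <= word_budget:
            kept.append(text)
            used += size

    # Where to put it: ranks 1, 3, ... fill from the front and ranks 2, 4, ...
    # fill from the back, so the weakest kept chunks land in the middle.
    return kept[0::2] + kept[1::2][::-1]


# Hypothetical (text, relevance score) pairs.
chunks = [
    ("refund policy", 0.9),
    ("office address", 0.1),
    ("shipping times", 0.6),
    ("warranty terms", 0.8),
    ("return labels", 0.4),
]

packed = pack_context(chunks, word_budget=8)
print(packed)
# ['refund policy', 'shipping times', 'return labels', 'warranty terms']
```

Reordering like this suits independent pieces such as search results. It would scramble material whose order carries meaning, like consecutive pages of a single argument.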

Your own memory test probably told you this already: the words in the middle vanished. The same thing can happen inside any long conversation, any pasted document, any context window that's been filled to the brim. The fix isn't more context. It's smarter context.