Claude Academy
Lesson 11 of 13 · AI Capabilities and Limitations
Try It Out: Steerability
Lesson 11 · 5 min

Getting started
  Intro to AI Capabilities and Limitations
  What We Mean by AI
  How AI Gets Its Character

Next Token Prediction
  Next Token Prediction
  Try It Out: Next Token Prediction

Knowledge
  Knowledge
  Try It Out: Knowledge

Working Memory
  Working Memory
  Try It Out: Working Memory

Steerability
  Steerability
  Try It Out: Steerability

Putting it all together and next steps
  When Properties Collide
  Next Steps

Course Quiz
Completion badge