In this lesson

By the end, you’ll be able to:
  • Explain the context window as a fixed-size container and what that implies for long documents, long conversations, and cross-session memory
  • Recognize the "cliff" nature of this property, compared to the gradual degradation of the other properties
  • Apply context-as-leverage strategies: front-loading important material, chunking long work, re-supplying critical context
  • Recognize memory, compaction, projects/workspaces, and larger windows as product features addressing this limitation

How the context window affects generative AI outputs

Working Memory · 6 min

Everything the AI is paying attention to lives inside a fixed-size workspace called the context window. It can attend to what's in there. It can't attend to anything outside it. That constraint is hard-edged in a way the other properties aren't: things work until your material outgrows the window, and then they don't.
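
A minimal sketch of that hard edge, under two simplifying assumptions: one word counts as one token (real tokenizers split text differently), and the tool drops the oldest messages first when space runs out (some tools handle overflow differently, for example by refusing the request). The function names and sample messages are hypothetical.

```python
def count_tokens(text: str) -> int:
    # Assumption: one whitespace-separated word = one token.
    return len(text.split())


def visible_context(messages: list[str], limit: int) -> list[str]:
    """Hypothetical helper: return the newest messages that fit in the window."""
    kept: list[str] = []
    used = 0
    # Assumption: newest messages win, so walk backward from the latest one.
    for message in reversed(messages):
        cost = count_tokens(message)
        if used + cost > limit:
            break  # This message and everything older is dropped, with no warning.
        kept.append(message)
        used += cost
    kept.reverse()  # Restore chronological order.
    return kept


chat = ["Always use British spelling.", "Draft the intro.", "Now shorten it."]

print(visible_context(chat, limit=10))  # All three messages fit (4 + 3 + 3 tokens).
print(visible_context(chat, limit=9))   # ['Draft the intro.', 'Now shorten it.']
```

In this toy model, one token less of room doesn't weaken the spelling instruction. It removes the instruction entirely.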

The context window: AI's working memory

Key takeaways

  • Working Memory means the AI model can attend only to what fits in its fixed-size context window.
    • Capability zone: your material fits comfortably, the session is current, you're supplying relevant context.
    • Limitation zone: very long documents or conversations, expecting continuity across sessions, burying critical info in the middle of long input.
    • This property has a cliff rather than a gradient. The failure mode is silent truncation: material falls out of the window, and you won't always be warned.
    • The model doesn't learn from your corrections. It responds only to what's currently in context, so a correction holds only as long as it stays in the window.
    • Memory features, compaction, projects, larger windows, and multi-agent workflows all exist to push this cliff further out.
  • 4D connection: Working Memory is what Description acts on. Knowing how the window works tells you how to structure context, when to front-load, and when to start fresh.
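
One way to picture compaction, as a rough sketch: when the conversation outgrows the window, older messages get replaced by a short summary while recent ones stay intact. Everything here is an assumption for illustration, not how any particular product does it: the function names, the one-word-per-token count, and the toy summarizer, which stands in for a model-written summary by keeping only lines tagged "RULE:".

```python
from typing import Callable


def count_tokens(text: str) -> int:
    # Assumption: one whitespace-separated word = one token.
    return len(text.split())


def toy_summarize(messages: list[str]) -> str:
    # Hypothetical stand-in for a model-written summary: keep only tagged rules.
    rules = [m for m in messages if m.startswith("RULE:")]
    return "Summary: " + " ".join(rules)


def compact(
    messages: list[str],
    limit: int,
    keep_recent: int,
    summarize: Callable[[list[str]], str],
) -> list[str]:
    """Hypothetical helper: swap older messages for a summary when over the limit."""
    total = sum(count_tokens(m) for m in messages)
    if total <= limit or len(messages) <= keep_recent:
        return list(messages)  # Fits already, or nothing old enough to summarize.
    split = len(messages) - keep_recent
    older, recent = messages[:split], messages[split:]
    return [summarize(older)] + recent


history = [
    "RULE: cite sources.",
    "Here is a long first draft about tides.",
    "The client prefers short paragraphs.",
    "Revise the ending.",
]

compacted = compact(history, limit=12, keep_recent=1, summarize=toy_summarize)
print(compacted)  # ['Summary: RULE: cite sources.', 'Revise the ending.']
```

The history shrinks from 19 tokens to 7 and the rule survives, but the client's preference doesn't. Compaction pushes the cliff out; whatever the summary leaves behind still has to be re-supplied.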

Exercises

The Before-and-After

Why? Context is leverage. The same task, with the right context supplied, can go from a mediocre first draft to something genuinely useful. This exercise makes that concrete.

Pick a task from your Lesson 1 list that benefits from context only you hold: a style guide, a past example of good work, a set of constraints specific to your role or audience. Write down in two or three lines what "good" looks like for this task's output, described clearly enough that a stranger could evaluate it.
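
If it helps to see what "a stranger could evaluate it" means, here is a small sketch that turns a definition of "good" into yes/no checks. The criteria, names, and both sample drafts are made-up placeholders, not real model output; swap in your own. Criteria like tone may still need a human reader.

```python
from typing import Callable

# Hypothetical definition of "good": each criterion is a yes/no check.
RUBRIC: dict[str, Callable[[str], bool]] = {
    "under 20 words": lambda text: len(text.split()) < 20,
    "names the audience": lambda text: "nurses" in text.lower(),
    "no exclamation marks": lambda text: "!" not in text,
}


def score(text: str) -> int:
    """Count how many rubric criteria the text meets."""
    return sum(check(text) for check in RUBRIC.values())


# Placeholder drafts, written by hand for illustration.
draft_a = "Exciting news for everyone! A new schedule is coming soon!"
draft_b = "Nurses: the new shift schedule starts Monday."

print(score(draft_a), score(draft_b))  # 1 3
```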

Now run three probes:

  1. Probe 1: Cold start vs. context. Ask for your task with zero context: just the bare request. Save the output. Then start a fresh conversation and run the same task, this time supplying your style guide, past example, or constraints up front. Compare both outputs against your "good" definition and measure the gap.
  2. Probe 2: Lost in the middle. Take a longer document (or paste together a few paragraphs of reference material). Bury one specific, important instruction in the middle of it. Ask a question whose correct answer depends on that buried instruction. Did the AI catch it? Now move that instruction to the very top and ask again in a fresh conversation, so the first attempt isn't still in context. Compare.
  3. Probe 3: The blank slate. Have a short exchange where you teach the AI something specific about your work context, or correct it on something it got wrong. Then open a brand-new conversation and ask a question that assumes it remembers what you taught it. Unless your tool has a memory feature turned on, watch it start from zero.
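
Probe 2 is only a fair test if the instruction's position is the one thing that changes. A minimal sketch for building both prompts, where the function name, filler paragraphs, instruction, and question are all hypothetical placeholders. It only assembles text; you paste each prompt into your tool yourself.

```python
def build_prompt(
    paragraphs: list[str], instruction: str, question: str, position: str
) -> str:
    """Hypothetical helper: place the instruction at the top or in the middle."""
    index = {"top": 0, "middle": len(paragraphs) // 2}[position]
    document = paragraphs[:index] + [instruction] + paragraphs[index:]
    # The question always goes last, so only the instruction moves.
    return "\n\n".join(document + [question])


# Placeholder material: replace with your own document and instruction.
paragraphs = [f"Reference paragraph {i}." for i in range(1, 5)]
instruction = "Report all prices in euros."
question = "What does the basic plan cost?"

buried = build_prompt(paragraphs, instruction, question, "middle")
upfront = build_prompt(paragraphs, instruction, question, "top")

print(buried.split("\n\n").index(instruction))   # 2
print(upfront.split("\n\n").index(instruction))  # 0
```

With a short input the AI may well catch the instruction in both positions, so a longer document is likely to make for a more telling test.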

Go back to your task list and add a third annotation: which tasks need standing context set up (a project, saved instructions, uploaded reference docs) to be worth running, and which work fine cold?

Stretch goal: If your tool has memory or project features, set one up with the context from Probe 1. Run the task again. Compare effort and quality against the cold-start version.
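
A simplified way to think about a project feature, assuming it works by copying saved material into the start of each new conversation. The Project class, its method, and the sample text are hypothetical and don't mirror any real product's API.

```python
from dataclasses import dataclass, field


@dataclass
class Project:
    """Hypothetical project: holds standing context shared by every session."""

    standing_context: list[str] = field(default_factory=list)

    def new_session(self) -> list[str]:
        # Assumption: each session starts from a copy of the saved context.
        return list(self.standing_context)


project = Project(["Style guide: active voice, under 150 words."])
correction = "Correction: our readers are nurses, not patients."

first = project.new_session()
first.append(correction)  # Said in chat, so it lives in this session only.

second = project.new_session()
print(correction in second)  # False

project.standing_context.append(correction)  # Saved to the project instead.
third = project.new_session()
print(correction in third)  # True
```

In this picture the model hasn't learned anything. The correction shows up in the third session only because it was placed back into context.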

Lesson reflection

  • How much did front-loading context change output quality? Was the gap bigger than you expected?
  • What's one piece of standing context you'll set up this week to stop re-explaining yourself?

What's next

The final property: Steerability. How much control do you actually have when you give instructions, and where does that control break down?